# desk_agent

The eval behind the latency cookbook: a desk assistant for auto claims at a made-up insurer, Acme Insurance. Every person, shop, claim, and policy in the data is invented, and any likeness to a real one is a coincidence. An adjuster hands the assistant one task about one claim, and the assistant follows a long policy manual in its system prompt, looks things up with tools, and finishes by calling the task's recorder tool. The package holds the tasks, the system prompt, the simulated tools, and the graders. It uses the standard library only and makes no API calls, so any agent loop can drive it.

## How the tasks were made

The 154 tasks in `data/final/` (50 letters, 54 quotes, and 50 pre-screens) were generated once from a fixed seed, which `meta.json` records. Loading the tasks never generates anything. A solver that applies the manual's rules computes each answer key, so every key follows from the manual and the task's own material.

The manual is the one from the cost optimization cookbook, with three parts added: a settlement procedure (Section 9), a parts catalogue (Appendix A), and the assistant's three tasks (Section 10). The assistant reaches the letter templates and the catalogue rows through `get_template` and `lookup_parts`, which keeps them out of the prompt.

Each task's `level` rates how much work it takes:

- Letters run A1 (a payment or full denial) to A2 (a partial denial or total loss).
- Quotes run B0 to B8, by how many of the manual's rules apply.
- Pre-screens run C0 to C4, by how many flagged prior claims the repair shop has in the ledger.

The notebook's blended figures give each of the three jobs a third of the weight and weight the levels equally within a job, so re-weight the per-job results for your own traffic.
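
A minimal sketch of that weighting, not the notebook's own code. It assumes rows carrying `type`, `level`, and `correct`. The `blend` helper, the type strings, and the sample rows are made up for illustration.

```python
from collections import defaultdict
from statistics import fmean


def blend(rows, job_weights=None):
    """Hypothetical helper: average tasks in a level, levels in a job, then jobs."""
    by_level = defaultdict(list)
    for row in rows:
        by_level[row["type"], row["level"]].append(row["correct"])

    # Each level counts once in its job, however many tasks it holds.
    by_job = defaultdict(list)
    for (job, _level), values in by_level.items():
        by_job[job].append(fmean(values))
    job_means = {job: fmean(levels) for job, levels in by_job.items()}

    # Default: equal weight per job, which is a third each for three jobs.
    if job_weights is None:
        job_weights = {job: 1 / len(job_means) for job in job_means}
    return sum(job_weights[job] * m for job, m in job_means.items())


# Made-up rows; the type strings are assumptions.
rows = [
    {"type": "letter", "level": "A1", "correct": True},
    {"type": "letter", "level": "A1", "correct": True},
    {"type": "letter", "level": "A1", "correct": True},
    {"type": "letter", "level": "A2", "correct": False},
    {"type": "quote", "level": "B0", "correct": True},
    {"type": "prescreen", "level": "C0", "correct": False},
]
my_traffic = {"letter": 0.6, "quote": 0.3, "prescreen": 0.1}
print(round(blend(rows), 3))              # 0.5
print(round(blend(rows, my_traffic), 3))  # 0.6
```

A plain mean over these six rows would be 4/6, because the three A1 letters would outweigh the single A2 letter.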

## How grading works

`grade(item, recorded)` takes the first recorder call, `{"name": ..., "args": ...}` or `None`, removes harmless differences of form, and checks the call against the task's key. A letter needs the right template, the right "Pay After Acceptance" entry for the loss state, and the template's approved wording with the decision's figures filled in. A quote needs the right verdict and an amount within 50 cents of the key's. A pre-screen needs exactly the prior claims that count and the right score. A task with no recorder call, or a call to the wrong recorder, is wrong. `grade` returns `correct` and diagnostic keys such as `ids_missed` and `amount_ok`.

## Functions

- `load_items("final")` returns the tasks as dicts. A loop may read `id`, `type`, `level`, `cluster`, `claim_id`, and `user_turn`, but only `user_turn` goes to the model. `cluster` is the unit to resample by: pre-screens at the same repair shop share one, and every other task has its own. `key` and fields starting with `_` belong to the tools and graders.
- `system_prompt(*, no_commentary=False)` returns the system prompt, with `NO_COMMENTARY` appended when asked.
- `tool_specs(*, big_pages=False)` returns five lookups and three recorders, ready to pass as `tools`. `RECORDERS` maps a task's type to its recorder, and `is_terminal(name)` is true for the recorders.
- `first_turn(item, *, prefetch=False, big_pages=False)` returns the first user message, which with `prefetch` also carries the claim record and, for a quote, page 1 of the estimate.
- `call_tool(item, name, args, *, big_pages=False)` returns a tool's result as a string, starting `"ERROR: "` on bad input. `big_pages` doubles the page sizes (estimate lines 15 to 30, ledger rows 10 to 20, catalogue numbers 20 to 40) and changes three tool descriptions, so pass the same value to `tool_specs`, `first_turn`, and `call_tool`.
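
One way to resample by `cluster` is a percentile bootstrap that draws whole clusters, sketched here. The bootstrap itself, the `cluster_interval` helper, the 95% level, and the sample rows are assumptions for illustration, and the notebook may compute its intervals differently.

```python
import random
from collections import defaultdict
from statistics import fmean


def cluster_interval(rows, n_boot=2000, seed=0):
    """Hypothetical helper: 95% percentile interval for unweighted accuracy."""
    by_cluster = defaultdict(list)
    for row in rows:
        by_cluster[row["cluster"]].append(row["correct"])
    clusters = list(by_cluster.values())

    rng = random.Random(seed)
    means = []
    for _ in range(n_boot):
        # Draw clusters with replacement; a cluster's tasks stay together.
        draw = rng.choices(clusters, k=len(clusters))
        means.append(fmean([c for group in draw for c in group]))
    means.sort()
    return means[int(0.025 * n_boot)], means[int(0.975 * n_boot) - 1]


# Made-up rows: two pre-screens share a shop, and the rest stand alone.
rows = [
    {"cluster": "shop-1", "correct": True},
    {"cluster": "shop-1", "correct": False},
    {"cluster": "task-3", "correct": True},
    {"cluster": "task-4", "correct": True},
]
print(cluster_interval(rows))
```

Pre-screens at one shop share a cluster, so resampling them one by one would treat related tasks as independent and could make the interval too narrow.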

`_gen/` holds the manual's text, the parts catalogue, and each task type's grader. The notebook's one-off demos read the same manual from there. The generators and solvers aren't included in the package, which reads `items.json` and `ledgers.json` from `data/final/`.

## Rules for the loop

An attempt gets `TURN_CAP` (16) model calls, and `TURN_CAP_MESSAGE` goes on every tool result of the last turn before the cap. In a turn with a recorder call, the first recorder call is the answer. The first turn with text and no tool call gets `NUDGE_MESSAGE`, and a second such turn ends the attempt with no answer. The notebook also marks an attempt wrong when a reply is cut off at `max_tokens` or refused.
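
A minimal sketch of these rules, not the notebook's `run_task()`. The `run_attempt` helper and the message and reply shapes are the sketch's own, and the two message texts and the `placeholder_recorder` name are placeholders. It reads "the last turn before the cap" as turn 15, so the final call sees the message, and it leaves out cut-off and refused replies.

```python
TURN_CAP = 16
# Placeholder texts; the package defines the real ones.
TURN_CAP_MESSAGE = "[cap message]"
NUDGE_MESSAGE = "[nudge message]"


def run_attempt(model, first_message, call_tool, is_terminal):
    """Hypothetical loop: return the first recorder call, or None."""
    messages = [{"role": "user", "content": first_message}]
    nudged = False
    for turn in range(1, TURN_CAP + 1):
        reply = model(messages)  # this sketch's shape: {"text": str, "tool_calls": list}
        messages.append({"role": "assistant", "content": reply})
        calls = reply["tool_calls"]

        # The first recorder call in the turn is the answer.
        for call in calls:
            if is_terminal(call["name"]):
                return call

        # No tool call: nudge the first time, give up the second time.
        if not calls:
            if nudged:
                return None
            nudged = True
            messages.append({"role": "user", "content": NUDGE_MESSAGE})
            continue

        results = [call_tool(c["name"], c["args"]) for c in calls]
        # Assumption: "the last turn before the cap" is turn TURN_CAP - 1.
        if turn == TURN_CAP - 1:
            results = [f"{r}\n{TURN_CAP_MESSAGE}" for r in results]
        messages.append({"role": "user", "content": results})
    return None  # cap reached without a recorder call


# A scripted model: one lookup, one text-only turn, then the recorder.
script = iter([
    {"text": "", "tool_calls": [{"name": "lookup_parts", "args": {}}]},
    {"text": "Working on it.", "tool_calls": []},
    {"text": "", "tool_calls": [{"name": "placeholder_recorder", "args": {}}]},
])
answer = run_attempt(
    model=lambda messages: next(script),
    first_message="made-up task",
    call_tool=lambda name, args: "made-up result",
    is_terminal=lambda name: name == "placeholder_recorder",
)
print(answer)  # {'name': 'placeholder_recorder', 'args': {}}
```

With the real package, `functools.partial(call_tool, item, big_pages=big_pages)` gives the two-argument `call_tool` this sketch expects, and the returned call has the shape `grade(item, recorded)` takes.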

## Running a sweep and the logs

No script here runs a full sweep. The notebook's `run_task()` follows the same rules as the loop we ran, except that it ends a task at `TIME_LIMIT`, which our loop didn't have.

In each round we ran every task once per setting in a shuffled order. `results/README.md` lists and counts the attempts we left out, such as those whose first call found the cache cold. In the sweep, each batch's system prompt began with a one-line session label, new in every round, so batches didn't share a cache. The label also set each batch's shuffled order. `run_task()` doesn't add it.

`results/sweep.jsonl` has one line per attempt that counts, holding:

- the setting: `round`, the fields of the notebook's `Config`, and `caching`, which is `"on"` on every line;
- the task: `task`, `type`, `level`, `cluster`, and `correct`;
- the task's token and seconds totals;
- each model call's seconds, first-token seconds (`call_first_token_secs`, the time to the call's first token, thinking included), and output and thinking tokens.

Seconds and first-token seconds are the service's own timing of each request, minus the time that request waited on a step only our test harness adds, plus a fixed 0.13 seconds per call to stand in for the network. Timings from your own client will therefore differ by your network.

`results/baseline.jsonl` has the baseline again, run without caching (`caching` is `"off"`), in the same fields, and `results/examples.jsonl` holds three of its tasks in the shape `baseline_task()` returns. `results/race.jsonl` holds the final run behind "Putting it all together", under the same loop rules, but its seconds are timed by our client and include the network; `results/README.md` describes its extra fields.
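
To compare the sweep's timings with your own, you can swap the fixed 0.13 seconds for your network's figure. This sketch assumes `call_first_token_secs` is a list with one entry per model call. The `first_token_medians` helper, the type strings, and the sample numbers are made up.

```python
import json
from collections import defaultdict
from statistics import median

NETWORK_SECS = 0.13  # the fixed per-call stand-in already in the logged values


def first_token_medians(lines, my_network_secs=NETWORK_SECS):
    """Hypothetical helper: median first-token seconds per task type."""
    by_type = defaultdict(list)
    for line in lines:
        row = json.loads(line)
        # Assumption: one entry per model call.
        for secs in row["call_first_token_secs"]:
            by_type[row["type"]].append(secs - NETWORK_SECS + my_network_secs)
    return {job: round(median(v), 2) for job, v in by_type.items()}


# Made-up lines; an open JSONL file can be passed in the same way.
sample = [
    '{"type": "quote", "call_first_token_secs": [0.9, 1.1, 1.3]}',
    '{"type": "letter", "call_first_token_secs": [0.8]}',
]
print(first_token_medians(sample))        # {'quote': 1.1, 'letter': 0.8}
print(first_token_medians(sample, 0.25))  # {'quote': 1.22, 'letter': 0.92}
```

Filter the lines to one setting first, or the medians mix settings. The swap doesn't apply to `results/race.jsonl`, whose seconds already include a real network.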
