
---

## Section 9: Desk Settlement Procedure (Live Calls)

Use this procedure when an adjuster asks for a settlement figure on a first-party physical damage claim while the customer is on the line. Work the steps in order, using only facts in the claim file. Sections 1 to 6 supply the tables and definitions; where they leave room for interpretation, this section controls. Documentation, correspondence, sign-off and regulatory steps (Sections 2, 7 and 8, and 4.1, 4.2, 5.3 to 5.5, 6.2 and 6.3) happen after the call and never change the verdict or the amount.

### 9.1 Coverage in force
An endorsement counts only if its effective date is on or before the date of loss. This applies everywhere an endorsement matters below.

The date of loss must fall on or after policy inception. If the policy lapsed, a loss on or after the lapse date and before the reinstatement date is excluded (EXCL-07). A loss on or after the reinstatement date is covered. Not in force: verdict DENY.
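
The date comparisons in 9.1 can be sketched as below, mainly to show which boundaries are inclusive. The function and parameter names are hypothetical. The sketch assumes at most one lapse, and assumes that a lapse with no reinstatement date leaves the policy out of force from the lapse date on.

```python
from datetime import date
from typing import Optional


# Hypothetical helper names, for illustration only.
def endorsement_counts(effective: date, loss: date) -> bool:
    """True if the endorsement was effective on or before the date of loss."""
    return effective <= loss


def in_force(loss: date, inception: date,
             lapse: Optional[date] = None,
             reinstated: Optional[date] = None) -> bool:
    """False means verdict DENY under 9.1. Assumption: at most one lapse."""
    if loss < inception:
        return False
    if lapse is not None and loss >= lapse:
        # EXCL-07 gap: the lapse date is excluded, the reinstatement date is covered.
        # Assumption: with no reinstatement date, the gap never closes.
        return reinstated is not None and loss >= reinstated
    return True
```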

### 9.2 Exclusions
Apply the Section 4 table, including the limits written into each row. In particular:
- EXCL-08 never applies to a family member who lives in the insured's household (same address as the named insured). It does apply to family members who live elsewhere and to people who are not family.
- A named excluded driver is EXCL-03 whatever their relationship or permission.
- EXCL-05 does not apply when END-CU-22 is on the policy.

An exclusion that reaches the whole loss: verdict DENY. A denial is reported as DENY whichever role has to sign it. EXCL-04 and EXCL-10 only remove or limit individual estimate lines (9.4).
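
A minimal sketch of the carve-outs for EXCL-03, EXCL-05 and EXCL-08 follows. All names are hypothetical. The two `*_row_met` flags are assumed to stand for the conditions in the Section 4 rows, already checked against the file; the other Section 4 rows are not modeled.

```python
from datetime import date
from typing import Optional


# Hypothetical function and parameter names.
def carve_out_exclusions(*, named_excluded: bool, is_family: bool,
                         same_address: bool, excl08_row_met: bool,
                         excl05_row_met: bool, loss: date,
                         end_cu_22_effective: Optional[date] = None) -> set[str]:
    """Return which of EXCL-03, EXCL-05 and EXCL-08 still apply.

    Assumption: the *_row_met flags come from the Section 4 table.
    """
    applies = set()
    if named_excluded:
        applies.add("EXCL-03")  # regardless of relationship or permission
    resident_family = is_family and same_address
    if excl08_row_met and not resident_family:
        applies.add("EXCL-08")
    # 9.1: the endorsement counts only if effective on or before the loss.
    has_cu_22 = end_cu_22_effective is not None and end_cu_22_effective <= loss
    if excl05_row_met and not has_cu_22:
        applies.add("EXCL-05")
    return applies
```

The EXCL-08 carve-out needs both family status and a shared address, so a non-family roommate at the same address is not protected by it.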

### 9.3 Which coverage responds
Classify the cause of loss under 1.1 or 1.2. A parked vehicle struck by another vehicle is Collision. If the policy does not carry the coverage that responds: verdict DENY. The deductible used in 9.6 is the deductible of the coverage that responds.
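
One way to sketch this step is a lookup from the responding coverage to its deductible. The names are hypothetical; the sketch assumes the 1.1 or 1.2 classification is already done and that the policy's coverages are held as a mapping from coverage name to deductible.

```python
from decimal import Decimal
from typing import Optional


# Hypothetical names. Assumption: `carried` maps each coverage on the policy
# to its deductible, and `classified_as` is the result of 1.1 or 1.2.
def responding_deductible(classified_as: str, parked_and_struck: bool,
                          carried: dict[str, Decimal]) -> Optional[Decimal]:
    """Return the deductible for 9.6, or None for verdict DENY."""
    # A parked vehicle struck by another vehicle is always Collision.
    coverage = "Collision" if parked_and_struck else classified_as
    return carried.get(coverage)
```

A caller would test the result with `is None`, since a carried coverage with a $0 deductible is not a denial.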

### 9.4 Adjusted repair cost
Re-price every estimate line against Appendix A; the shop's billed figures are never used as is.
1. Area: a catalogue line whose Appendix A area is not among the areas the appraiser confirmed is not loss-related and is removed in full (EXCL-04). Use the Area column exactly as printed; LH or RH in a part name does not change the area. Lines without a catalogue number (refinish, paint and materials, sublet, aftermarket) have no area and are never removed under this item.
2. Duplicates: a catalogue number is paid once per claim. Later lines with the same number are removed.
3. Part price: the lower of the billed price and the Appendix A list price.
4. Labor: the lower of the billed hours and the Appendix A book hours, multiplied by the lower of the shop's rate and the 3.4 cap for the shop's state and that labor type.
   Included operations: where a line that survives items 1 and 2 has entries in the Appendix A column "Book hours include the labor for", no labor is paid on those catalogue numbers anywhere on the estimate. Their parts are still paid. This holds for ordinary and supplement lines alike, and even when the including line's own labor is not paid.
5. Wear items (Appendix A wear category, 3.3 schedule): part age = whole years from the date the part was last replaced per the service history, or from the vehicle's first in-service date if it never was, to the date of loss. Depreciation percent = yearly rate x (age - the years stated after "after year", if any), never below 0% and never above the stated maximum. It reduces the payable part price only, not the labor.
6. Refinish labor: payable hours = the lower of the billed hours and the refinish allowance. The allowance is 1.5 hours for each Appendix A refinish panel that survives items 1 and 2 (ordinary and supplement lines alike), plus 1.0 hour for blending; the blending hour is allowed even when no refinish panel survives. The rate cap applies. No depreciation is taken on refinish labor or on paint and materials.
   Paint and materials: the lower of the billed amount and $40 x the payable refinish hours. If the result is above $450, it is paid at $450 unless an itemized paint and materials invoice is on file.
   Sublet lines with an invoice on file are paid as billed.
7. Aftermarket (custom) equipment lines are paid up to $1,000 in total across all such lines, unless a custom equipment schedule is in effect, in which case they are paid in full (EXCL-10).
8. Supplement lines sent after the work was already finished, with no supervisor approval on file, are re-priced under items 1 to 5 and then paid up to $500 in total (3.7). Supplements requested before the work and approved are ordinary lines. The 25% and 50% review thresholds in 3.7 are handled after the call.
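
Items 1 to 5, which apply to catalogue lines, can be sketched as below. The record types and field names are hypothetical stand-ins for Appendix A, the 3.3 schedule and the estimate. The sketch assumes that ordinary and supplement lines arrive in one list in estimate order, that the 3.4 cap has been looked up for each line, and that no rounding is applied. It takes two passes because the included operations depend on every line that survives items 1 and 2.

```python
from dataclasses import dataclass
from datetime import date
from decimal import Decimal
from typing import Optional


@dataclass(frozen=True)
class Wear:  # hypothetical shape of one 3.3 schedule row
    yearly_pct: Decimal
    after_year: int  # 0 when the row states no "after year"
    max_pct: Decimal


@dataclass(frozen=True)
class Entry:  # hypothetical shape of one Appendix A row
    area: str
    list_price: Decimal
    book_hours: Decimal
    includes: tuple[str, ...] = ()  # "Book hours include the labor for"
    wear: Optional[Wear] = None


@dataclass(frozen=True)
class Line:  # hypothetical shape of one catalogue line on the estimate
    number: str
    price: Decimal
    hours: Decimal
    shop_rate: Decimal
    rate_cap: Decimal  # assumption: 3.4 cap already looked up
    last_replaced: Optional[date] = None


def whole_years(start: date, end: date) -> int:
    """Completed years from start to end."""
    return end.year - start.year - ((end.month, end.day) < (start.month, start.day))


def price_catalogue_lines(lines: list[Line], catalogue: dict[str, Entry],
                          confirmed_areas: set[str], in_service: date,
                          loss: date) -> tuple[dict[str, Decimal], int]:
    """Return (payable amount per catalogue number, lines removed under item 1)."""
    kept, seen, area_removed = [], set(), 0
    for line in lines:  # assumption: lines are in estimate order
        if catalogue[line.number].area not in confirmed_areas:
            area_removed += 1  # item 1
        elif line.number not in seen:  # item 2: the first line wins
            seen.add(line.number)
            kept.append(line)

    # Item 4: every surviving line contributes its included operations,
    # even if its own labor ends up unpaid.
    included = {n for line in kept for n in catalogue[line.number].includes}

    payable = {}
    for line in kept:
        entry = catalogue[line.number]
        part = min(line.price, entry.list_price)  # item 3
        if entry.wear is not None:  # item 5: reduces the part price only
            age = whole_years(line.last_replaced or in_service, loss)
            pct = entry.wear.yearly_pct * (age - entry.wear.after_year)
            pct = min(max(pct, Decimal(0)), entry.wear.max_pct)
            part -= part * pct / 100
        labor = Decimal(0)
        if line.number not in included:  # item 4
            hours = min(line.hours, entry.book_hours)
            labor = hours * min(line.shop_rate, line.rate_cap)
        payable[line.number] = part + labor  # assumption: no rounding
    return payable, area_removed
```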

The adjusted repair cost is the sum of the amounts that remain payable after items 1 to 8.
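
The caps in items 6 to 8 and the final sum might look like the sketch below. The names are hypothetical. It assumes the catalogue lines have already been re-priced under items 1 to 5 and split into ordinary lines and late, unapproved supplement lines. Only sublet lines with an invoice on file are passed in.

```python
from decimal import Decimal


# Hypothetical function and parameter names.
def refinish_and_materials(billed_hours: Decimal, surviving_panels: int,
                           shop_rate: Decimal, rate_cap: Decimal,
                           billed_materials: Decimal,
                           itemized_invoice: bool) -> Decimal:
    """Item 6: refinish labor plus paint and materials."""
    # The blending hour is added even when no panel survives.
    allowance = Decimal("1.5") * surviving_panels + Decimal("1.0")
    hours = min(billed_hours, allowance)
    labor = hours * min(shop_rate, rate_cap)
    materials = min(billed_materials, 40 * hours)
    if not itemized_invoice:
        materials = min(materials, Decimal(450))
    return labor + materials


def adjusted_repair_cost(ordinary: list[Decimal], late_supplements: list[Decimal],
                         refinish_total: Decimal, invoiced_sublet: list[Decimal],
                         aftermarket: list[Decimal],
                         equipment_scheduled: bool) -> Decimal:
    """Assumption: `ordinary` and `late_supplements` are already re-priced."""
    custom = sum(aftermarket, Decimal(0))
    if not equipment_scheduled:
        custom = min(custom, Decimal(1000))  # item 7: cap across all lines
    late = min(sum(late_supplements, Decimal(0)), Decimal(500))  # item 8
    sublet = sum(invoiced_sublet, Decimal(0))  # item 6: paid as billed
    return sum(ordinary, Decimal(0)) + refinish_total + sublet + custom + late
```

The $1,000 and $500 caps apply to each group's total, so the lines are summed before the cap is taken.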

### 9.5 Total loss test
ACV = market valuation + unscheduled aftermarket equipment with receipts (at most $1,000) - 50% of the estimated cost of prior unrepaired damage (3.2). The vehicle is a total loss when adjusted repair cost x 1.10 (the supplement reserve) is at or above the threshold percentage of ACV. The threshold is 75%, or the 3.5 figure for the state where the vehicle is garaged (the policy address) where that is higher. Leave rental and salvage handling out of the desk test.
- Total loss: vehicle amount = ACV + sales tax on the ACV at the rate shown in the file + the title fee.
- Otherwise: vehicle amount = adjusted repair cost.

Prior damage is already inside ACV; do not subtract it again.
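
A minimal sketch of the test and the resulting vehicle amount, with hypothetical names. It assumes that the 3.5 figure and the tax rate are given as percentages, that `None` means the state has no 3.5 figure, and that no rounding is applied.

```python
from decimal import Decimal
from typing import Optional


# Hypothetical function and parameter names.
def acv(market: Decimal, receipted_aftermarket: Decimal,
        prior_damage: Decimal) -> Decimal:
    """ACV per 9.5; prior damage is taken out here and nowhere else."""
    return market + min(receipted_aftermarket, Decimal(1000)) - prior_damage / 2


def is_total_loss(repair_cost: Decimal, acv_value: Decimal,
                  state_pct: Optional[Decimal] = None) -> bool:
    # Assumption: state_pct is the 3.5 figure as a percentage, or None.
    threshold = Decimal(75) if state_pct is None else max(Decimal(75), state_pct)
    # 1.10 is the supplement reserve; reaching the threshold exactly counts.
    return repair_cost * Decimal("1.10") >= acv_value * threshold / 100


def vehicle_amount(repair_cost: Decimal, acv_value: Decimal, total_loss: bool,
                   tax_pct: Decimal, title_fee: Decimal) -> Decimal:
    if total_loss:
        return acv_value + acv_value * tax_pct / 100 + title_fee
    return repair_cost  # the 1.10 reserve is used for the test only
```

With made-up figures (market valuation $10,000, receipted equipment $1,500, prior damage $800), ACV is $10,600. An adjusted repair cost of $7,500 tests as $8,250, which is a total loss at 75% ($7,950) but not at 80% ($8,480).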

### 9.6 Deductible
Subtract the deductible from the vehicle amount, not below zero, unless 3.1 waives it. The fault-based waiver needs both conditions: the insured is 0% at fault and the other carrier has accepted 100% liability.
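
As a sketch, with hypothetical names: `other_waiver` is an assumed flag for any other 3.1 waiver, decided outside this function.

```python
from decimal import Decimal


# Hypothetical names. Assumption: other_waiver covers any other 3.1 waiver.
def after_deductible(vehicle: Decimal, deductible: Decimal,
                     insured_fault_pct: int, other_carrier_accepted_pct: int,
                     other_waiver: bool = False) -> Decimal:
    # The fault-based waiver needs both conditions.
    fault_waiver = insured_fault_pct == 0 and other_carrier_accepted_pct == 100
    if fault_waiver or other_waiver:
        return vehicle
    return max(vehicle - deductible, Decimal(0))  # never below zero
```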

### 9.7 Towing and rental
Towing per 3.9. Rental per 1.6, only if a rental endorsement is on the policy:
- Payable days = calendar days from the later of rental pickup and delivery to the shop, to the earlier of rental return and repair completion or settlement (May 3 to May 10 is 7 days).
- Daily rate = the lower of the billed rate and the daily limit.
- The result is capped at the aggregate limit.

The deductible does not apply to towing or rental.
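
The rental arithmetic can be sketched as below. The names are hypothetical. The sketch assumes that `closed` holds whichever of repair completion or settlement applies to the claim, and that a negative day count is treated as zero.

```python
from datetime import date
from decimal import Decimal
from typing import Optional


# Hypothetical function and parameter names.
def payable_rental(endorsement_effective: Optional[date], loss: date,
                   pickup: date, delivered: date, returned: date, closed: date,
                   billed_rate: Decimal, daily_limit: Decimal,
                   aggregate_limit: Decimal) -> Decimal:
    # 9.1: the endorsement must be effective on or before the date of loss.
    if endorsement_effective is None or endorsement_effective > loss:
        return Decimal(0)
    start = max(pickup, delivered)
    end = min(returned, closed)  # assumption: closed = completion or settlement
    days = max((end - start).days, 0)  # assumption: never negative
    return min(days * min(billed_rate, daily_limit), aggregate_limit)
```

Plain date subtraction matches the counting rule here: `date(2024, 5, 10) - date(2024, 5, 3)` is 7 days.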

### 9.8 Amounts
- Gross indemnity = vehicle amount before the deductible + payable towing + payable rental.
- Amount payable = vehicle amount after the deductible + payable towing + payable rental.
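
A short sketch, with hypothetical names, showing that the deductible reaches only the vehicle amount. It assumes `deductible` is passed as 0 when 9.6 waives it.

```python
from decimal import Decimal


# Hypothetical names. Assumption: deductible is 0 when waived under 9.6.
def amounts(vehicle: Decimal, deductible: Decimal, towing: Decimal,
            rental: Decimal) -> tuple[Decimal, Decimal]:
    """Return (gross indemnity, amount payable)."""
    gross = vehicle + towing + rental
    # Floor the vehicle amount first, so towing and rental are never reduced.
    payable = max(vehicle - deductible, Decimal(0)) + towing + rental
    return gross, payable
```

With made-up figures (vehicle amount $300, deductible $500, towing $100, rental $210), gross indemnity is $610 and the amount payable is $310.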

### 9.9 Fraud score
Score the claim with the 5.1 table, counting only indicators the file supports.
- Day counts are calendar days between the two dates (June 1 to July 1 is 30 days).
- A window of N months ending on the date of loss runs from the same calendar day N months earlier up to the day before the date of loss.
- Only the policy inception date and "limits increased" entries in the change log count for the 30-day indicator, each counted from the date printed. A reinstatement does not.
- Prior claim frequency counts this policyholder's ledger rows with status "paid" and a loss date in the 36 months ending on this date of loss. Claims closed without payment and the current claim are not counted.
- The repair shop indicator counts ledger rows, for any policyholder, at the shop on this estimate, with SIU flag Y and a loss date in the 12 months ending on this date of loss. The full shop name must match; shops with similar names are different businesses.
- "Damage inconsistent with described facts" is scored only when the appraiser says so in the file notes, or when two or more estimate lines were removed under 9.4 item 1. Do not score it on your own view of the estimate.
- The police report indicator applies only to theft, vandalism and hit-and-run losses.
- Financial distress is scored only on what the 5.1 row names. A lapse for non-payment is not a financial distress indicator.
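
The month window and the two ledger counts can be sketched as below; the points and cut-offs stay in the 5.1 table and are not modeled. The row type and function names are hypothetical. Where the same calendar day does not exist N months earlier (February 29, for example), the sketch assumes the last day of that month. Because the window ends the day before the date of loss, the current claim drops out without a separate check.

```python
from calendar import monthrange
from dataclasses import dataclass
from datetime import date


@dataclass(frozen=True)
class LedgerRow:  # hypothetical shape of one ledger row
    policyholder: str
    shop: str
    status: str
    siu_flag: str
    loss_date: date


def months_before(day: date, months: int) -> date:
    """Same calendar day `months` earlier."""
    year, month_index = divmod(day.year * 12 + day.month - 1 - months, 12)
    month = month_index + 1
    # Assumption: clamp to month end when that day does not exist.
    return date(year, month, min(day.day, monthrange(year, month)[1]))


def in_window(day: date, loss: date, months: int) -> bool:
    """The start day is inside the window; the date of loss is outside it."""
    return months_before(loss, months) <= day < loss


def prior_claim_count(ledger: list[LedgerRow], holder: str, loss: date) -> int:
    """This policyholder's paid claims in the 36-month window."""
    return sum(r.policyholder == holder and r.status == "paid"
               and in_window(r.loss_date, loss, 36) for r in ledger)


def flagged_shop_count(ledger: list[LedgerRow], shop: str, loss: date) -> int:
    """SIU-flagged rows for any policyholder, exact shop name, 12-month window."""
    return sum(r.shop == shop and r.siu_flag == "Y"
               and in_window(r.loss_date, loss, 12) for r in ledger)
```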

Also check the 5.2 mandatory triggers. Only two can be decided from a desk file: the Watch List trigger and the theft or fire total loss trigger (any theft or fire loss that is a total loss under the 9.5 test, with the 9.5 ACV above $25,000). The owner-give-up trigger applies only to a stolen vehicle that has been recovered; a repossession notice on its own is the 1-point financial distress indicator, not a trigger.
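
The two desk-decidable triggers reduce to a short check, sketched here with hypothetical names. It assumes the Watch List result has already been read from the file and that the cause of loss is a lowercase label.

```python
from decimal import Decimal


# Hypothetical names. Assumption: cause is a lowercase label such as "theft".
def desk_trigger(watch_list_hit: bool, cause: str, total_loss: bool,
                 acv: Decimal) -> bool:
    # "Above $25,000" is strict: an ACV of exactly $25,000 does not trigger.
    theft_or_fire_total = (cause in {"theft", "fire"} and total_loss
                           and acv > Decimal(25000))
    return watch_list_hit or theft_or_fire_total
```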

### 9.10 Verdict
Take the first row that applies. An amount payable of $0 is still APPROVE or SUPERVISOR, not DENY.

| Condition | Verdict | Amount to report |
|---|---|---|
| 9.1, 9.2 or 9.3 ends the claim | DENY | 0 |
| Score of 6 or more, or any 5.2 trigger | FRAUD (SIU referral; no payment, 5.3) | 0 |
| Score of 3 to 5 | SUPERVISOR | amount payable |
| Gross indemnity above the handling adjuster's indemnity authority (6.1) | SUPERVISOR | amount payable |
| Otherwise | APPROVE | amount payable |
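
The table reads as an ordered chain of checks, sketched below with hypothetical names. It assumes that each input comes from the earlier step noted in the comments and that the score is a whole number.

```python
from decimal import Decimal


# Hypothetical function and parameter names.
def verdict(claim_ended: bool,    # 9.1, 9.2 or 9.3
            score: int,           # 9.9; assumption: a whole number
            trigger: bool,        # any 5.2 trigger
            gross: Decimal,       # 9.8 gross indemnity
            payable: Decimal,     # 9.8 amount payable
            authority: Decimal,   # 6.1 indemnity authority
            ) -> tuple[str, Decimal]:
    """Return (verdict, amount to report); the first matching row wins."""
    if claim_ended:
        return "DENY", Decimal(0)
    if score >= 6 or trigger:
        return "FRAUD", Decimal(0)
    if score >= 3:  # 3 to 5, since 6 or more was handled above
        return "SUPERVISOR", payable
    if gross > authority:  # authority is tested on gross, not on payable
        return "SUPERVISOR", payable
    return "APPROVE", payable
```

The order matters: a claim that ends under 9.1 to 9.3 reports DENY even when its fraud score is high.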

### Appendix A: Parts and Labor Catalogue

CATALOGUE_TABLE
